# Slack Plugin

This plugin integrates Slack with Claude Code, providing tools to search, read, and send Slack messages.

## Commands

- `/slack:summarize-channel <channel-name>` — Summarize recent activity in a Slack channel
- `/slack:find-discussions <topic>` — Find discussions about a specific topic across Slack channels
- `/slack:draft-announcement <topic>` — Draft a well-formatted Slack announcement and save it as a draft
- `/slack:standup` — Generate a standup update based on your recent Slack activity
- `/slack:channel-digest <channel1, channel2, ...>` — Get a digest of recent activity across multiple Slack channels
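
The commands above take one of three argument shapes: none, a single value, or a comma-separated list. The sketch below illustrates those shapes. It is not the plugin's implementation: `parse_command` and the sample channel names and topic are for illustration only.

```python
PREFIX = "/slack:"


# Hypothetical helper for illustration only; not part of the plugin.
def parse_command(line: str) -> tuple[str, list[str]]:
    """Split a command line into its name and its argument list."""
    if not line.startswith(PREFIX):
        raise ValueError(f"not a Slack plugin command: {line!r}")
    name, _, rest = line[len(PREFIX):].strip().partition(" ")
    rest = rest.strip()
    if not rest:
        # No arguments, as with /slack:standup.
        return name, []
    if name == "channel-digest":
        # Split on commas, then strip leading "#" and whitespace from each name.
        return name, [c.strip().lstrip("#").strip() for c in rest.split(",")]
    # The remaining text is a single channel name or topic.
    return name, [rest]


# Sample channel names and topic are hypothetical.
print(parse_command("/slack:standup"))
# ('standup', [])
print(parse_command("/slack:find-discussions release planning"))
# ('find-discussions', ['release planning'])
print(parse_command("/slack:channel-digest general, engineering"))
# ('channel-digest', ['general', 'engineering'])
```

In this sketch, a multi-word topic stays intact as one argument, and only `channel-digest` treats commas as separators.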

## Skills

- **slack-messaging** — Guidance for composing well-formatted Slack messages using mrkdwn syntax
- **slack-search** — Guidance for effectively searching Slack to find messages, files, channels, and people
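
A minimal sketch of the kind of syntax these skills cover: a mrkdwn message and a Slack search query. mrkdwn differs from Markdown (bold is `*text*`, links are `<url|label>`). The helper names, sample text, URL, channel, and date are hypothetical, and the `in:` and `after:` modifiers are assumed from Slack's general search syntax rather than taken from the skills themselves.

```python
from datetime import date
from typing import Optional


# All helpers below are hypothetical and not part of the plugin.
def escape(text: str) -> str:
    """Escape Slack's control characters; '&' goes first to avoid double-escaping."""
    return text.replace("&", "&amp;").replace("<", "&lt;").replace(">", "&gt;")


def format_announcement(title: str, body: str, url: str, label: str) -> str:
    """Build a mrkdwn message: bold title, body text, then a labeled link."""
    return f"*{escape(title)}*\n{escape(body)}\n<{url}|{escape(label)}>"


def build_query(terms: str, channel: Optional[str] = None,
                after: Optional[date] = None) -> str:
    """Append optional search modifiers (assumed syntax) to the search terms."""
    parts = [terms]
    if channel:
        parts.append(f"in:#{channel}")
    if after:
        parts.append(f"after:{after.isoformat()}")
    return " ".join(parts)


# Sample values are hypothetical.
print(format_announcement("Q&A session", "Bring questions.",
                          "https://example.com/notes", "Notes"))
# *Q&amp;A session*
# Bring questions.
# <https://example.com/notes|Notes>
print(build_query("deploy", channel="engineering", after=date(2024, 1, 15)))
# deploy in:#engineering after:2024-01-15
```

Escaping only the user-supplied text leaves the angle brackets that form the link untouched.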
