# Slack Plugin

This repository contains the configuration needed to integrate Slack with Cursor IDE and Claude Code. The plugin lets your agents work directly with your Slack workspace, so you can search messages, send messages, manage canvases, and more using natural language.

## Features

The Slack Model Context Protocol (MCP) server provides the following capabilities:

- **Search**: Find messages, files, users, and channels (both public and private)
- **Messaging**: Send messages, retrieve channel histories, and access threaded conversations
- **Canvas**: Create and share formatted documents, and export their content as Markdown
- **User Management**: Retrieve user profiles, including custom fields and status information

## Prerequisites

Before setting up the Slack MCP server, ensure you have:

- Cursor IDE or the Claude Code CLI installed
- Access to a Slack workspace where an admin has approved the MCP integration
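
For the Claude Code route, a quick check that the required command-line tools are on your `PATH` can save a failed install. This is a minimal sketch: `check_command` is a hypothetical helper, and it assumes `git` and `claude` are the only binaries you need. It cannot confirm admin approval.

```bash
# Hypothetical helper: report whether a command is available on PATH.
check_command() {
  if command -v "$1" >/dev/null 2>&1; then
    echo "found: $1"
  else
    echo "missing: $1"
  fi
}

# Assumption: git (to clone the plugin) and claude (to load it) are sufficient.
for cmd in git claude; do
  check_command "$cmd"
done
```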

## Installation

Choose the installation method for your client:

### Claude Code

If you're using the Claude Code CLI, clone this repository and load it as a local plugin:

```bash
git clone https://github.com/slackapi/slack-mcp-plugin.git
cd slack-mcp-plugin
claude --plugin-dir ./
```

The Slack MCP server is configured automatically when the plugin loads, and you will be prompted to authenticate with your Slack workspace via OAuth.

The Claude Code plugin uses the following MCP configuration (`.mcp.json`):

```json
{
  "mcpServers": {
    "slack": {
      "type": "http",
      "url": "https://mcp.slack.com/mcp",
      "oauth": {
        "clientId": "1601185624273.8899143856786",
        "callbackPort": 3118
      }
    }
  }
}
```
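
The `callbackPort` value suggests that the OAuth redirect is received on a local port, so sign-in may fail if another process already holds it. The Bash sketch below checks this by trying a connection to that port on `127.0.0.1`, and it relies on `callbackPort` sitting on a single line as in the file above. All three function names are hypothetical.

```bash
# Hypothetical helper: print the integer value of "callbackPort" from a file.
# Assumption: the key and its value are on the same line.
read_callback_port() {
  sed -n 's/.*"callbackPort":[[:space:]]*\([0-9][0-9]*\).*/\1/p' "$1"
}

# Hypothetical helper: succeed if a TCP connection to the port is accepted.
# Uses Bash's /dev/tcp redirection to connect to 127.0.0.1.
port_in_use() {
  (exec 3<>"/dev/tcp/127.0.0.1/$1") 2>/dev/null
}

# Hypothetical helper: report whether the configured callback port looks free.
check_callback_port() {
  port=$(read_callback_port "$1")
  if [ -z "$port" ]; then
    echo "no callbackPort found in $1" >&2
    return 2
  fi
  if port_in_use "$port"; then
    echo "port $port is in use"
    return 1
  fi
  echo "port $port appears free"
}
```

From the cloned repository, run `check_callback_port .mcp.json` before starting `claude`.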

### Cursor

Click the **Add to Cursor** button to install the Slack MCP server, or follow the steps below to configure it manually:

[![Install MCP Server](https://cursor.com/deeplink/mcp-install-dark.svg)](https://cursor.com/en-US/install-mcp?name=slack&config=eyJ1cmwiOiJodHRwczovL21jcC5zbGFjay5jb20vbWNwIiwiYXV0aCI6eyJDTElFTlRfSUQiOiIzNjYwNzUzMTkyNjI2Ljg5MDM0NjkyMjg5ODIifX0%3D)
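
If you want to see what the button installs before clicking it, the link's `config` parameter is URL-encoded Base64. This small sketch decodes it; the value is copied from the link above, the variable names are illustrative, and it assumes a `base64` tool that accepts `--decode`.

```bash
# The config query parameter, copied from the Add to Cursor link.
config='eyJ1cmwiOiJodHRwczovL21jcC5zbGFjay5jb20vbWNwIiwiYXV0aCI6eyJDTElFTlRfSUQiOiIzNjYwNzUzMTkyNjI2Ljg5MDM0NjkyMjg5ODIifX0%3D'

# %3D is the URL-encoded "=" padding; restore it, then decode the Base64.
# Assumption: the local base64 tool supports --decode.
decoded=$(printf '%s' "$config" | sed 's/%3D/=/g' | base64 --decode)
echo "$decoded"
# {"url":"https://mcp.slack.com/mcp","auth":{"CLIENT_ID":"3660753192626.8903469228982"}}
```

The decoded JSON matches the `slack` entry used in Step 3.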

#### Step 1: Open Cursor Settings

Navigate to **Cursor → Settings → Cursor Settings** (or use the keyboard shortcut `Cmd+,` on macOS, `Ctrl+,` on Windows/Linux).

#### Step 2: Navigate to the MCP Tab

In Cursor Settings, click the **MCP** tab to view your MCP server configurations.

#### Step 3: Add Slack MCP Configuration

Add the following configuration to connect to the remote Slack MCP server:

```json
{
  "mcpServers": {
    "slack": {
      "url": "https://mcp.slack.com/mcp",
      "auth": {
        "CLIENT_ID": "3660753192626.8903469228982"
      }
    }
  }
}
```

Save the configuration. A connect button appears once the server is added; click it to authenticate with your Slack workspace.
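
If you prefer the terminal, the same configuration can be written straight to a file. This is a minimal sketch: `write_cursor_config` is a hypothetical helper, and it assumes Cursor reads global MCP servers from `~/.cursor/mcp.json`, so confirm the path for your Cursor version.

```bash
# Hypothetical helper: write the Slack MCP config to the given path.
# Refuses to overwrite an existing file, which may define other servers.
write_cursor_config() {
  target="$1"
  if [ -e "$target" ]; then
    echo "$target already exists; add the slack entry by hand" >&2
    return 1
  fi
  mkdir -p "$(dirname "$target")"
  cat > "$target" <<'EOF'
{
  "mcpServers": {
    "slack": {
      "url": "https://mcp.slack.com/mcp",
      "auth": {
        "CLIENT_ID": "3660753192626.8903469228982"
      }
    }
  }
}
EOF
}

# Usage (assumed global config path):
#   write_cursor_config "$HOME/.cursor/mcp.json"
```

You still need to click the connect button in the **MCP** tab to complete authentication.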

## Usage Examples

Once configured, you can interact with Slack through your AI assistant using natural language:

- **Search messages**: "Search for messages about the product launch in the last week"
- **Send messages**: "Send a message to the #general channel saying the deployment is complete"
- **Find users**: "Who is the user with the email john@example.com?"
- **Access threads**: "Show me the conversation thread from that message"
- **Create canvases**: "Create a canvas document with our meeting notes"
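
With Claude Code, prompts like these can also be sent from a script using print mode (`-p`). The sketch below assumes you have already completed OAuth in an interactive session and that your permission settings allow the Slack tools to run without a prompt. `ask_slack`, `CLAUDE_BIN`, and `PLUGIN_DIR` are hypothetical names.

```bash
# Hypothetical settings: the CLI to run and the location of the cloned plugin.
CLAUDE_BIN="${CLAUDE_BIN:-claude}"
PLUGIN_DIR="${PLUGIN_DIR:-./slack-mcp-plugin}"

# Hypothetical helper: send one prompt non-interactively with the plugin loaded.
# Assumption: OAuth is complete and the Slack tools are already permitted.
ask_slack() {
  "$CLAUDE_BIN" -p "$1" --plugin-dir "$PLUGIN_DIR"
}

# Usage:
#   ask_slack "Search for messages about the product launch in the last week"
```

Read-only prompts such as searches are a safer starting point for scripts than prompts that send messages.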

## Documentation & Resources

- [Official Slack MCP Server Documentation](https://docs.slack.dev/ai/mcp-server/)

## Notes & Limitations

- **Remote server only**: This configuration connects to Slack's hosted MCP server. Running the server locally is neither required nor supported.
- **Admin approval required**: Your Slack workspace administrator must approve the MCP integration before you can use this plugin.

## Questions or Issues?

For questions about the Slack MCP server or help with integration issues, see the [official Slack documentation](https://docs.slack.dev/ai/mcp-server/) or contact your workspace administrator.
