---
description: Get a digest of recent activity across multiple Slack channels
---

Given the comma-separated channel names provided in $ARGUMENTS:

1. Split the argument on commas into individual channel names. Strip surrounding whitespace and any leading `#` from each name.

2. For each channel:
   a. Use `slack_search_channels` to find the channel ID.
   b. Use `slack_read_channel` to read recent messages, with a limit of 50 messages per channel to keep the volume manageable.
   c. Summarize the key activity in that channel: main topics, decisions, questions, and notable messages.

3. Present the digest in this format:

   ```
   *Channel Digest — <today's date>*

   *#channel-1*
   - Summary point 1
   - Summary point 2

   *#channel-2*
   - Summary point 1
   - Summary point 2

   ...
   ```

4. Keep each channel's summary to 3-5 bullet points, and never more than 5. Focus on what's actionable or noteworthy.

5. If a channel has no recent activity, note that it's been quiet and mention when the last message was posted (if visible).

6. If a channel name can't be found, let the user know and continue with the remaining channels.
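
The steps above can be sketched as a small function that shows the parsing, the per-channel loop, and the two fallback cases in one place. This is a minimal sketch under stated assumptions: `find_channel`, `read_channel`, and `summarize` are hypothetical stand-ins for `slack_search_channels`, `slack_read_channel`, and the summarization step, and their signatures are not the real tool interfaces. The `(date, text)` message shape, the ISO date format, and the fallback wording are also assumptions.

```python
from datetime import date
from typing import Callable, List, Optional, Tuple

Message = Tuple[date, str]  # Assumption: (posted date, message text)

MESSAGE_LIMIT = 50  # Per-channel read limit from step 2
MAX_BULLETS = 5  # Upper bound from step 4


def parse_channels(arguments: str) -> List[str]:
    """Split on commas, strip whitespace and leading '#', drop empty entries."""
    names = (part.strip().lstrip("#").strip() for part in arguments.split(","))
    return [name for name in names if name]


def build_digest(
    arguments: str,
    find_channel: Callable[[str], Optional[str]],  # Hypothetical lookup helper
    read_channel: Callable[[str, int], List[Message]],  # Hypothetical reader
    summarize: Callable[[List[Message]], List[str]],  # Hypothetical summarizer
    today: date,
) -> str:
    # \u2014 is the dash used in the digest header template.
    lines = [f"*Channel Digest \u2014 {today.isoformat()}*"]
    for name in parse_channels(arguments):
        lines += ["", f"*#{name}*"]

        channel_id = find_channel(name)
        if channel_id is None:
            # Step 6: report the miss and move on to the next channel.
            lines.append("- Channel not found; skipped.")
            continue

        messages = read_channel(channel_id, MESSAGE_LIMIT)
        points = summarize(messages)  # Empty when there is no recent activity
        if not points:
            # Step 5: note the quiet channel, with the last post date if visible.
            if messages:
                last = max(posted for posted, _ in messages)
                lines.append(f"- Quiet; last message on {last.isoformat()}.")
            else:
                lines.append("- Quiet; no messages visible.")
            continue

        # Step 4: cap the number of bullets per channel.
        lines += [f"- {point}" for point in points[:MAX_BULLETS]]
    return "\n".join(lines)


if __name__ == "__main__":
    # Hypothetical in-memory data standing in for Slack.
    ids = {"general": "C1"}
    history = {"C1": [(date(2024, 1, 9), "Release moved to Friday")]}
    print(build_digest(
        "#general, #missing",
        ids.get,
        lambda channel_id, limit: history[channel_id][:limit],
        lambda messages: [text for _, text in messages],
        date(2024, 1, 10),
    ))
```

Handling the not-found and quiet cases inside the loop means one bad channel name never blocks the digest for the remaining channels.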
