---
description: Draft a well-formatted Slack announcement and save it as a draft
---

Given the topic or context provided in $ARGUMENTS:

1. Ask the user the following clarifying questions, skipping any that the provided context already answers:
   - Which channel should this announcement be posted in?
   - Who is the target audience?
   - What is the key message or call to action?
   - Is there a deadline or date to highlight?
   - Which tone is appropriate: formal, casual, or urgent?

2. Compose the announcement following Slack formatting best practices:
   - Use Slack's mrkdwn syntax: `*bold*` for emphasis (not `**bold**`), `_italic_` for secondary emphasis, and `>` at the start of a line for callouts.
   - Lead with the most important information; don't bury the point.
   - Use a clear, descriptive opening line that works as a headline.
   - Keep paragraphs short (2-3 sentences max).
   - Use bullet points for lists of items or action steps.
   - Use relevant emoji sparingly to aid scanning (e.g., `:mega:` for announcements, `:calendar:` for dates, `:point_right:` for action items).
   - End with a clear call to action or next step, if there is one.

3. Present the draft to the user for review. Offer to adjust tone, length, or formatting.

4. Once the user approves, use `slack_search_channels` to find the target channel's ID, then pass that ID and the approved text to `slack_send_message_draft` to create the draft in Slack.

5. Tell the user that the draft is ready and that they can review and send it from the Slack client.
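
Step 2 can be sketched as follows, to show the intended message layout. This is a minimal sketch: `compose_announcement`, its parameters, and all sample values are hypothetical.

```python
def compose_announcement(headline, paragraphs, deadline=None,
                         action_items=(), call_to_action=None):
    """Hypothetical helper: build mrkdwn text in the order step 2 suggests."""
    # The headline comes first, bolded with single asterisks (not **double**).
    parts = [f":mega: *{headline}*", *paragraphs]
    if deadline:
        # A leading ">" turns the date into a callout.
        parts.append(f"> :calendar: *{deadline}*")
    if action_items:
        # One plain-text bullet per line.
        parts.append("\n".join(f"- {item}" for item in action_items))
    if call_to_action:
        parts.append(f":point_right: {call_to_action}")
    # Blank lines between parts keep each section short and scannable.
    return "\n\n".join(parts)


message = compose_announcement(
    "Office closed Friday",
    ["The office is closed for maintenance."],
    deadline="Friday",
    action_items=["Take your laptop home", "Move in-person meetings online"],
    call_to_action="Reply in thread with questions.",
)
print(message)
```

Composing is separate from saving, so the review in step 3 can happen between them, and nothing reaches Slack until the user approves.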
