---
description: Find discussions about a specific topic across Slack channels
---

Given the topic provided in $ARGUMENTS:

1. Use the `slack_search_public` tool to search for messages matching the topic. Phrase the topic as a natural-language question first to get semantic results.
2. If the semantic search returns few relevant results, follow up with a keyword search using key terms from the topic.
3. For the most relevant results, use `slack_read_thread` to fetch the full thread so you capture the complete context of each discussion.
4. Present the results organized by relevance:
   - For each discussion, show the channel name, who started it, the date, and a brief summary of the conversation.
   - Group related discussions together if they span multiple channels.
   - Highlight any conclusions, decisions, or unresolved questions.
5. Limit output to the 5-10 most relevant discussions to keep results manageable.
6. If no results are found, suggest alternative search terms or broader queries the user could try.
