---
description: Generate a standup update based on your recent Slack activity
---

1. Use `slack_read_user_profile` (with no `user_id`) to get the current user's profile information, including their user ID and display name.

2. Search for the user's recent messages using `slack_search_public` with the filter `from:<@USER_ID>` and `after:` set to yesterday's date. This captures messages from the last working day.

3. Review the messages found and categorize them into standup themes, each matching a section of the format in step 5:
   - **What I worked on** (Done): Topics, projects, or tasks the user discussed or contributed to
   - **What I'm working on next** (Doing): Upcoming work, plans, or follow-ups the user mentioned
   - **Blockers**: Questions the user asked that went unanswered, issues they raised, or explicit mentions of being stuck

4. For messages in threads, use `slack_read_thread` to get the full context so you can accurately describe what the user contributed.

5. Format the standup as:
   ```
   *Standup for <display name> — <today's date>*

   *Done:*
   - Item 1
   - Item 2

   *Doing:*
   - Item 1

   *Blockers:*
   - None / Item 1
   ```

6. Present the standup to the user for review. They can edit it or ask you to post it to a specific channel.
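
The date logic in step 2 and the format in step 5 can be sketched as follows. This is a minimal sketch, not part of the command itself: the helpers `build_query` and `format_standup` and the sample values are hypothetical. It uses `YYYY-MM-DD` dates, and an empty Blockers section shows "None".

```python
from datetime import date, timedelta


def build_query(user_id: str, today: date) -> str:
    """Hypothetical helper: the search filter string for step 2."""
    # Step 2 sets `after:` to yesterday's date.
    cutoff = today - timedelta(days=1)
    return f"from:<@{user_id}> after:{cutoff.isoformat()}"


def format_standup(name: str, today: date, done: list, doing: list, blockers: list) -> str:
    """Hypothetical helper: render the template from step 5."""

    def section(title: str, items: list) -> str:
        bullets = [f"- {item}" for item in items]
        return "\n".join([f"*{title}:*"] + bullets)

    # \u2014 is the dash used in the template's header line.
    header = f"*Standup for {name} \u2014 {today.isoformat()}*"
    # An empty Blockers section lists a single "None" item, as in the template.
    parts = [header, section("Done", done), section("Doing", doing), section("Blockers", blockers or ["None"])]
    return "\n\n".join(parts)


# Hypothetical user ID; for 2024-06-10, yesterday's date is 2024-06-09.
print(build_query("U123", date(2024, 6, 10)))  # from:<@U123> after:2024-06-09
```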
