---
description: Summarize recent activity in a Slack channel
---

Given the channel name provided in $ARGUMENTS:

1. Strip any leading `#` from the channel name, then use the `slack_search_channels` tool to find the matching channel ID.
2. Use the `slack_read_channel` tool with that channel ID to read recent messages (the default limit is 100 messages).
3. For each message that has thread replies, use the `slack_read_thread` tool to read the thread so the summary captures threaded discussions.
4. Produce a concise summary organized by topic or theme. The summary should include:
   - An overview of the main topics discussed
   - Key decisions or action items mentioned
   - Notable announcements or updates
   - Active threads and their conclusions (if any)
5. Keep the summary scannable by using short bullet points grouped by topic. Attribute statements to the people who made them when it matters (e.g., decisions, action items).
6. If the channel has very little recent activity, say so and note when the most recent message was posted.
