---
name: slack-messaging
description: Guidance for composing well-formatted, effective Slack messages using mrkdwn syntax
---

# Slack Messaging Best Practices

This skill covers mrkdwn syntax, message structure, thread etiquette, and tone for composing well-formatted, effective Slack messages.

## When to Use

Apply this skill whenever you compose or draft a Slack message or help the user write one, including when using `slack_send_message`, `slack_send_message_draft`, or `slack_create_canvas`.

## Slack Formatting (mrkdwn)

Slack uses its own markup syntax called **mrkdwn**, which differs from standard Markdown. Always use mrkdwn when composing Slack messages:

| Format | Syntax | Notes |
|--------|--------|-------|
| Bold | `*text*` | Single asterisks, NOT double |
| Italic | `_text_` | Underscores |
| Strikethrough | `~text~` | Single tildes, NOT double |
| Code (inline) | `` `code` `` | Backticks |
| Code block | `` ```code``` `` | Triple backticks |
| Quote | `> text` | Greater-than sign at the start of the line |
| Link | `<url\|display text>` | Pipe-separated in angle brackets |
| User mention | `<@U123456>` | User ID in angle brackets |
| Channel mention | `<#C123456>` | Channel ID in angle brackets |
| Bulleted list | `- item` or `• item` | Dash or bullet character |
| Numbered list | `1. item` | Number followed by period |
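
The bold, link, and mention syntax in the table can be wrapped in small helpers. This is a minimal sketch: the function names, the URL, and the message wording are hypothetical, and the IDs are the table's placeholders. It also escapes `&`, `<`, and `>` in link labels, because Slack treats those three as control characters.

```python
# All helper names here are hypothetical, not part of any Slack SDK or MCP tool.
def escape(text: str) -> str:
    # Replace "&" first so the entities added afterward are not escaped twice.
    return text.replace("&", "&amp;").replace("<", "&lt;").replace(">", "&gt;")


def bold(text: str) -> str:
    return f"*{text}*"  # single asterisks


def link(url: str, label: str) -> str:
    return f"<{url}|{escape(label)}>"  # URL first, display text after the pipe


def user(user_id: str) -> str:
    return f"<@{user_id}>"  # takes an ID, not a display name


def channel(channel_id: str) -> str:
    return f"<#{channel_id}>"  # takes an ID, not a channel name


# Placeholder IDs and a hypothetical URL.
spec = link("https://example.com/spec", "Q&A spec")
message = f"{user('U123456')} please review {spec} in {channel('C123456')} by {bold('Friday')}"
print(message)
```

Escape only the human-readable text: running `escape` over the finished message would also escape the angle brackets that make links and mentions work.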

### Common Mistakes to Avoid

- Do NOT use `**bold**` (double asterisks). Slack uses `*bold*` (single asterisks).
- Do NOT use `## headers`. Slack messages do not support Markdown headers; put `*bold text*` on its own line instead.
- Do NOT use `[text](url)` for links. Slack uses the `<url|text>` format.
- Do NOT use `---` for horizontal rules. Slack does not render them.
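
These four mistakes can be corrected mechanically when a draft starts out as Markdown. The following is a rough, regex-based sketch rather than a full converter: `markdown_to_mrkdwn` and the sample draft are hypothetical, and it assumes the draft contains no code spans or code blocks.

```python
import re


# Hypothetical helper. Assumes the input has no code spans or code blocks,
# since their contents would be rewritten too.
def markdown_to_mrkdwn(text: str) -> str:
    out = []
    for line in text.splitlines():
        # Horizontal rule: replace it with a blank line.
        if re.fullmatch(r"\s*-{3,}\s*", line):
            out.append("")
            continue
        # Header: turn it into Markdown bold, which the next step converts.
        # The required whitespace after "#" leaves "#general" untouched.
        header = re.fullmatch(r"#{1,6}\s+(.*)", line)
        if header:
            title = header.group(1).replace("**", "")
            line = f"**{title}**"
        # **bold** becomes *bold*
        line = re.sub(r"\*\*(.+?)\*\*", r"*\1*", line)
        # [text](url) becomes <url|text>
        line = re.sub(r"\[([^\]]+)\]\(([^)\s]+)\)", r"<\2|\1>", line)
        out.append(line)
    return "\n".join(out)


draft = "## Release\n**v2** is out.\n---\nSee [notes](https://example.com/notes)."
print(markdown_to_mrkdwn(draft))
```

The sketch leaves Markdown's `*italic*` alone, which Slack would show as bold, so reread the result before sending.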

## Message Structure Guidelines

- **Lead with the point.** Put the most important information in the first line. Many people read Slack on mobile or in notifications where only the first line shows.
- **Keep it short.** Aim for 1-3 short paragraphs. If the message needs more than that, consider using a Canvas instead.
- **Use line breaks generously.** Walls of text are hard to read. Separate distinct thoughts with blank lines.
- **Use bullet points for lists.** Anything with 3+ items should be a list, not a run-on sentence.
- **Bold key information.** Use `*bold*` for names, dates, deadlines, and action items so they stand out when scanning.
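
These guidelines can be sketched as a small composer that puts the point first, separates thoughts with blank lines, and turns 3+ items into a list. The function names and sample text are hypothetical, and treating each blank-line-separated block as one paragraph is an assumption.

```python
# Hypothetical helpers illustrating the structure guidelines.
def format_items(items: list[str]) -> str:
    # Three or more items become a bulleted list; fewer stay inline.
    if len(items) >= 3:
        return "\n".join(f"- {item}" for item in items)
    return " and ".join(items)


def compose(point: str, *paragraphs: str) -> str:
    # The point comes first; blank lines separate distinct thoughts.
    return "\n\n".join([point, *paragraphs])


def consider_canvas(message: str) -> bool:
    # Assumption: each blank-line-separated block counts as one paragraph.
    return len(message.split("\n\n")) > 3


message = compose(
    "*Deploy freeze* starts *Friday*.",  # key information in bold
    format_items(["Merge open PRs", "Tag the release", "Update the runbook"]),
)
print(message)
```

Because `point` is a required first argument, the first line shown in a notification always carries the main information.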

## Thread vs. Channel Etiquette

- **Reply in threads** when responding to a specific message to keep the main channel clean.
- **Use `reply_broadcast`** (which also posts the thread reply to the channel) only when the reply contains information everyone in the channel needs to see.
- **Post in the channel** (not a thread) when starting a new topic, making an announcement, or asking a question to the whole group.
- **Don't start a new thread** to continue an existing conversation. Find the original message and reply to it.
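
The choice between a channel post, a thread reply, and a broadcast reply comes down to two arguments. This sketch assumes the field names of the Slack Web API method `chat.postMessage` (`channel`, `text`, `thread_ts`, `reply_broadcast`); the MCP tools may name their parameters differently. `build_post` and the timestamp are hypothetical, and nothing is sent.

```python
from typing import Optional


# Hypothetical helper. Assumption: field names follow chat.postMessage.
def build_post(channel: str, text: str,
               thread_ts: Optional[str] = None,
               broadcast: bool = False) -> dict:
    if broadcast and thread_ts is None:
        raise ValueError("broadcast only applies to thread replies")
    payload = {"channel": channel, "text": text}
    if thread_ts is not None:
        # Timestamp of the original (parent) message, kept as a string.
        payload["thread_ts"] = thread_ts
        if broadcast:
            # Also show this reply in the main channel.
            payload["reply_broadcast"] = True
    return payload


parent_ts = "1700000000.000100"  # made-up timestamp of the original message

new_topic = build_post("C123456", "Who owns the release checklist?")
reply = build_post("C123456", "I can take it.", thread_ts=parent_ts)
update = build_post("C123456", "Release moved to *Friday*.",
                    thread_ts=parent_ts, broadcast=True)
print(new_topic, reply, update, sep="\n")
```

Defaulting `broadcast` to `False` keeps replies out of the main channel unless the caller opts in.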

## Tone and Audience

- Match the tone to the channel: `#general` is usually more formal than `#random`.
- Prefer emoji reactions over reply messages for simple acknowledgments. The MCP tools can't add reactions, so suggest that the user add one manually when appropriate.
- When writing announcements, use a clear structure: context, key info, call to action.
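
One possible way to hold an announcement to that three-part structure is to make each part a required field. This is a minimal sketch; the `Announcement` class and all sample wording are hypothetical.

```python
from dataclasses import dataclass


# Hypothetical template: context, key info, call to action.
@dataclass
class Announcement:
    context: str
    key_info: list[str]
    call_to_action: str

    def render(self) -> str:
        # One bullet per key fact, with blank lines between the three parts.
        details = "\n".join(f"- {fact}" for fact in self.key_info)
        return "\n\n".join([self.context, details, self.call_to_action])


announcement = Announcement(
    context="*The staging database is moving* to a new cluster.",
    key_info=["When: *Tuesday*", "Downtime: about 30 minutes", "Owner: <@U123456>"],
    call_to_action="*Action:* pause staging jobs by *Monday evening*.",
)
print(announcement.render())
```

Keeping the context to one line that states the news lets the announcement still lead with the point.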
