---
name: slack-search
description: Guidance for effectively searching Slack to find messages, files, channels, and people
---

# Slack Search

This skill explains how to search Slack effectively for messages, files, channels, and people.

## When to Use

Apply this skill whenever you need to find information in Slack. This includes when a user asks you to locate messages, conversations, files, or people, and when you need to gather context before answering a question about what's happening in Slack.

## Search Tools Overview

| Tool | Use When |
|------|----------|
| `slack_search_public` | Searching public channels only. Does not require user consent. |
| `slack_search_public_and_private` | Searching all channels including private, DMs, and group DMs. Requires user consent. |
| `slack_search_channels` | Finding channels by name or description. |
| `slack_search_users` | Finding people by name, email, or role. |
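
The table can be read as a small decision rule. Here is a minimal sketch of it. The tool names come from the table, while `choose_search_tool`, its parameters, and the `target` labels are hypothetical. It also assumes that file searches go through the same two tools as message searches.

```python
def choose_search_tool(
    target: str, include_private: bool = False, has_consent: bool = False
) -> str:
    """Hypothetical helper: pick a tool name for a search request."""
    if target == "channels":
        return "slack_search_channels"
    if target == "people":
        return "slack_search_users"
    # Assumption: messages and files share the public/private search tools.
    if include_private:
        # Private channels, DMs, and group DMs need user consent first.
        if not has_consent:
            raise PermissionError("Ask the user for consent before a private search.")
        return "slack_search_public_and_private"
    return "slack_search_public"


print(choose_search_tool("messages"))  # slack_search_public
```

Defaulting to the public tool means consent is only requested when the question needs private content.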

## Search Strategy

### Start Broad, Then Narrow

1. Begin with a simple keyword or natural language question.
2. If the search returns too many results, add filters (`in:`, `from:`, date ranges).
3. If it returns too few, remove filters and try synonyms or related terms.
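
These steps can be sketched as a loop. The `refine_search` helper, the `search` callable (a stand-in for whichever search tool you call), and the result thresholds are all assumptions for illustration.

```python
from typing import Callable


def refine_search(
    search: Callable[[str], list],  # hypothetical wrapper around a search tool
    keywords: str,
    filters: list[str],
    synonyms: list[str],
    min_results: int = 1,   # assumed threshold for "too few"
    max_results: int = 20,  # assumed threshold for "too many"
) -> tuple[str, list]:
    """Hypothetical helper: start broad, then narrow or rephrase."""
    query = keywords
    results = search(query)
    if len(results) > max_results:
        # Too many: add filters one at a time until the set is manageable.
        for extra in filters:
            candidate = f"{query} {extra}"
            narrowed = search(candidate)
            if len(narrowed) < min_results:
                continue  # this filter was too strict, so drop it
            query, results = candidate, narrowed
            if len(results) <= max_results:
                break
    elif len(results) < min_results:
        # Too few: try related terms and keep the first one that works.
        for term in synonyms:
            alternative = search(term)
            if len(alternative) >= min_results:
                return term, alternative
    return query, results
```

Adding filters one at a time makes it easy to see which one removed the results you wanted.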

### Choose the Right Search Mode

- **Natural language questions** (e.g., "What is the deadline for project X?") — Best for fuzzy, conceptual searches where you don't know exact keywords.
- **Keyword search** (e.g., `project X deadline`) — Best for finding specific, exact content.

### Use Multiple Searches

Don't rely on a single search. Break complex questions into smaller searches:
- Search for the topic first
- Then search for specific people's contributions
- Then search in specific channels
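
Overlapping searches often return the same message more than once. This minimal sketch runs the three passes and merges the results. The `search_in_passes` helper, the `search` callable and the `message_key` callable are hypothetical.

```python
from typing import Callable, Hashable


def search_in_passes(
    search: Callable[[str], list[dict]],  # hypothetical search tool wrapper
    message_key: Callable[[dict], Hashable],  # returns a unique key per message
    topic: str,
    user_ids: list[str],
    channels: list[str],
) -> list[dict]:
    """Hypothetical helper: search by topic, then people, then channels."""
    queries = [topic]
    queries += [f"{topic} from:<@{user_id}>" for user_id in user_ids]
    queries += [f"{topic} in:{channel}" for channel in channels]

    merged: dict[Hashable, dict] = {}
    for query in queries:
        for message in search(query):
            # setdefault keeps the first copy and ignores later duplicates.
            merged.setdefault(message_key(message), message)
    return list(merged.values())
```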

## Search Modifiers Reference

### Location Filters
- `in:channel-name` — Search within a specific channel
- `in:<#C123456>` — Search in channel by ID
- `-in:channel-name` — Exclude a channel
- `in:<@U123456>` — Search in DMs with a user

### User Filters
- `from:<@U123456>` — Messages from a specific user (by ID)
- `from:username` — Messages from a user (by Slack username)
- `to:me` — Messages sent directly to you
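
IDs and names use different syntax in the location and user filters. This sketch shows one way to pick the right form. The helper names are hypothetical, and the ID check is an assumed heuristic based on the `C123456` and `U123456` examples: an uppercase `C` or `U` followed by uppercase letters or digits.

```python
import re

# Assumed ID shapes, modeled on the example IDs in this skill.
CHANNEL_ID = re.compile(r"C[A-Z0-9]+")
USER_ID = re.compile(r"U[A-Z0-9]+")


def in_filter(target: str) -> str:
    """Hypothetical helper: build an in: filter from a name or an ID."""
    if CHANNEL_ID.fullmatch(target):
        return f"in:<#{target}>"  # channel by ID
    if USER_ID.fullmatch(target):
        return f"in:<@{target}>"  # DMs with a user
    return f"in:{target}"         # channel by name


def from_filter(user: str) -> str:
    """Hypothetical helper: build a from: filter from a username or an ID."""
    return f"from:<@{user}>" if USER_ID.fullmatch(user) else f"from:{user}"


print(in_filter("C123456"), from_filter("U123456"))  # in:<#C123456> from:<@U123456>
```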

### Content Filters
- `is:thread` — Only threaded messages
- `has:pin` — Pinned messages
- `has:link` — Messages containing links
- `has:file` — Messages with file attachments
- `has::emoji:` — Messages with a specific reaction

### Date Filters
- `before:YYYY-MM-DD` — Messages before a date
- `after:YYYY-MM-DD` — Messages after a date
- `on:YYYY-MM-DD` — Messages on a specific date
- `during:month` — Messages during a specific month (e.g., `during:january`)
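
Combining `after:` and `before:` gives a date range. The sketch below assumes both filters exclude the date they name, so it pads each end by one day to cover the full range. The `date_range_filter` helper is hypothetical.

```python
from datetime import date, timedelta


def date_range_filter(start: date, end: date) -> str:
    """Hypothetical helper: filter covering start through end, inclusive."""
    if start > end:
        raise ValueError("start must not be later than end")
    if start == end:
        return f"on:{start.isoformat()}"  # a single day has its own filter
    # Assumption: after: and before: exclude the named date, so pad by a day.
    day = timedelta(days=1)
    return f"after:{(start - day).isoformat()} before:{(end + day).isoformat()}"


print(date_range_filter(date(2025, 1, 1), date(2025, 1, 31)))
# after:2024-12-31 before:2025-02-01
```

If the bounds turn out to be inclusive, the padding only adds a day of extra results at each end rather than hiding matches.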

### Text Matching
- `"exact phrase"` — Match an exact phrase
- `-word` — Exclude messages containing a word
- `wild*` — Wildcard matching (minimum 3 characters before `*`)
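
Text matching and modifiers combine into one space-separated search string. Here is a minimal sketch that assembles them and enforces the wildcard minimum. The `build_query` helper, its parameters, and the sample terms and channel name are hypothetical.

```python
from typing import Sequence


def build_query(
    words: Sequence[str] = (),
    phrases: Sequence[str] = (),
    exclude: Sequence[str] = (),
    modifiers: Sequence[str] = (),
) -> str:
    """Hypothetical helper: join terms and modifiers into a search string."""
    for word in words:
        # A trailing wildcard needs at least 3 characters before the "*".
        if word.endswith("*") and len(word) - 1 < 3:
            raise ValueError(f"wildcard prefix too short: {word}")
    parts = list(words)
    parts += [f'"{phrase}"' for phrase in phrases]  # exact phrases
    parts += [f"-{word}" for word in exclude]       # excluded words
    parts += modifiers                              # in:, from:, has:, dates
    return " ".join(parts)


# Sample values only; "engineering" is a made-up channel name.
print(build_query(["deploy*"], ["release notes"], ["staging"], ["in:engineering", "has:link"]))
# deploy* "release notes" -staging in:engineering has:link
```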

## File Search

To search for files, set the `content_types="files"` parameter and add a type filter to the search text:
- `type:images` — Image files
- `type:documents` — Document files
- `type:pdfs` — PDF files
- `type:spreadsheets` — Spreadsheet files
- `type:canvases` — Slack Canvases

Example: set `content_types="files"` and search for `type:pdfs budget after:2025-01-01`.
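
This sketch keeps the `content_types` parameter separate from the search text when building tool arguments. The `file_search_args` helper is hypothetical, and `query` holds the search text.

```python
from typing import Optional

# Type filters listed in this section.
FILE_TYPES = {"images", "documents", "pdfs", "spreadsheets", "canvases"}


def file_search_args(
    keywords: str, file_type: str, after: Optional[str] = None
) -> dict[str, str]:
    """Hypothetical helper: build arguments for a file search."""
    if file_type not in FILE_TYPES:
        raise ValueError(f"unknown file type: {file_type}")
    parts = [f"type:{file_type}", keywords]
    if after:
        parts.append(f"after:{after}")  # expects YYYY-MM-DD
    return {"query": " ".join(parts), "content_types": "files"}


print(file_search_args("budget", "pdfs", after="2025-01-01")["query"])
# type:pdfs budget after:2025-01-01
```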

## Following Up on Results

After finding relevant messages:
- Use `slack_read_thread` to get the full thread context for any threaded message.
- Use `slack_read_channel` with `oldest`/`latest` timestamps to read surrounding messages for context.
- Use `slack_read_user_profile` to identify a user when their ID appears in results.

## Common Pitfalls

- **Boolean operators don't work.** `AND`, `OR`, and `NOT` are not supported. Use spaces for an implicit AND, use `-` for exclusion, and run a separate search for each alternative instead of `OR`.
- **Parentheses don't work.** Don't try to group search terms with `()`.
- **Search is not real-time.** Very recent messages (last few seconds) may not appear in search results. Use `slack_read_channel` for the most recent messages.
- **Private channels require consent.** Use `slack_search_public_and_private` when you need to include private channels, and get user consent first.
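
Without `OR` or parentheses, one workaround is to expand a grouped question into several flat searches. This minimal sketch takes the Cartesian product of the alternatives, so `(outage OR incident) AND billing NOT test` becomes two supported queries. The `expand_alternatives` helper and the sample terms are hypothetical.

```python
from itertools import product


def expand_alternatives(*groups: list[str]) -> list[str]:
    """Hypothetical helper: one flat query per combination of alternatives.

    Terms within a group are alternatives (OR). Groups are joined with
    spaces, which act as an implicit AND.
    """
    return [" ".join(combination) for combination in product(*groups)]


# Sample terms only; "-test" uses the exclusion prefix in place of NOT.
for query in expand_alternatives(["outage", "incident"], ["billing"], ["-test"]):
    print(query)
# outage billing -test
# incident billing -test
```

The number of searches is the product of the group sizes, so keep the lists of alternatives short.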
